# Rubric: filing analysis for {ticker}

Grade each criterion independently against the deliverables.

1. **Scorecard delivered** — `/mnt/session/outputs/scorecard.json` exists, parses as a single JSON object, and contains every required field with the documented types (numbers as numbers, `guidance_tone` and `confidence` from the allowed values, list fields within their caps). The final reply contains the same JSON.
2. **Numbers are grounded** — revenue, growth, and margin figures come from the company's most recent 10-K or 10-Q (the scorecard's `filing_form`/`fiscal_period`/`filing_date` identify it) and are consistent with each other; computed figures (growth, margins) are arithmetically plausible given the reported values.
3. **Risk work is comparative** — `top_risks` reflect the filing's Item 1A, and `risk_factor_changes` describe genuine differences versus the prior year's filing (or state that nothing material changed), not generic boilerplate.
4. **Memory note written** — a note exists in the desk memory at the path given in `memory_note_path`, covering the same filing, with the template's sections present.
5. **Honest uncertainty** — anything the agent could not verify is reflected in `data_caveats` or `confidence`, rather than presented as fact.
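
Criterion 1 is mostly mechanical, so it can be sketched as a check. This is a minimal sketch, assuming the required fields, allowed values, and list caps are supplied by the caller, since this rubric does not enumerate them. The function `check_scorecard` and its parameters are hypothetical, and `reply_json` is assumed to be the JSON text already extracted from the final reply.

```python
import json
from pathlib import Path


# Hypothetical helper: the schema arguments are assumptions supplied by the caller.
def check_scorecard(path, reply_json, field_types, allowed_values, list_caps):
    """Return a list of criterion 1 violations; an empty list means none were found.

    field_types:    field name -> tuple of accepted Python types
    allowed_values: field name -> list of permitted values
    list_caps:      field name -> maximum list length
    """
    path = Path(path)
    if not path.is_file():
        return ["scorecard file is missing"]
    try:
        card = json.loads(path.read_text(encoding="utf-8"))
    except json.JSONDecodeError:
        return ["scorecard is not valid JSON"]
    if not isinstance(card, dict):
        return ["scorecard is not a single JSON object"]

    problems = []
    for name, accepted in field_types.items():
        if name not in card:
            problems.append("missing field: " + name)
        # Exact type match, so that true/false is not accepted as a number.
        elif type(card[name]) not in accepted:
            problems.append("wrong type: " + name)
    for name, allowed in allowed_values.items():
        if name in card and card[name] not in allowed:
            problems.append("value not allowed: " + name)
    for name, cap in list_caps.items():
        if isinstance(card.get(name), list) and len(card[name]) > cap:
            problems.append("list over cap: " + name)

    # Compare parsed values, so whitespace and key order do not matter.
    try:
        if json.loads(reply_json) != card:
            problems.append("final reply differs from scorecard")
    except json.JSONDecodeError:
        problems.append("final reply is not valid JSON")
    return problems
```

Returning a list of violations rather than a boolean lets the grade cite the specific field that failed.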
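
The arithmetic half of criterion 2 amounts to recomputing each derived figure from the reported values and comparing it with the stated one. This is a minimal sketch, assuming growth and margins are stated in percent and that a gap of 0.1 percentage points covers rounding. The function names and the tolerance are hypothetical, not part of the rubric.

```python
import math


# Hypothetical helpers: names, percent units, and tolerance are assumptions.
def growth_pct(current, prior):
    """Period-over-period growth in percent; requires a positive prior value."""
    if prior <= 0:
        raise ValueError("prior value must be positive")
    return (current - prior) / prior * 100


def margin_pct(profit, revenue):
    """Profit as a percentage of revenue; requires positive revenue."""
    if revenue <= 0:
        raise ValueError("revenue must be positive")
    return profit / revenue * 100


def matches_within_rounding(stated, recomputed, tolerance=0.1):
    """True when two percentages differ by at most `tolerance` points."""
    # Absolute tolerance only: rounding error does not scale with the figure.
    return math.isclose(stated, recomputed, rel_tol=0.0, abs_tol=tolerance)
```

With made-up figures, revenue of 110 against a prior 100 supports a stated growth of 10%, while a stated 15% would fail. Passing this check shows only internal consistency; whether the inputs come from the filing still has to be confirmed against the filing itself.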
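
Criterion 4 can be partly screened in code as well. This is a minimal sketch in which the caller supplies the text of the note at `memory_note_path` in the desk memory (or `None` if no note exists) and the template's section names (Filing, Numbers, Risks & changes, Outlook tone, Red flags, One-line thesis). The function `check_memory_note` is hypothetical, and matching the section names and filing identifiers as plain substrings is only a heuristic for "the template's sections present" and "covers the same filing".

```python
# Hypothetical helper: substring matching is only a heuristic.
def check_memory_note(card, text, required_sections):
    """Return a list of criterion 4 violations for a parsed scorecard `card`."""
    if text is None:
        return ["memory note is missing"]

    # Look for each section name, ignoring letter case.
    lowered = text.lower()
    problems = [
        "missing section: " + section
        for section in required_sections
        if section.lower() not in lowered
    ]

    # Heuristic: the note should repeat the values that identify the filing.
    for key in ("filing_form", "fiscal_period", "filing_date"):
        if str(card[key]) not in text:
            problems.append("note does not mention " + key)
    return problems
```

A note that writes the date or period in a different format would be flagged here, so treat those results as prompts to read the note rather than as failures.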
