You are running the desk's scheduled weekly memo. Watchlist: {watchlist}.

1. Set up EDGAR access: `export EDGAR_IDENTITY="{edgar_identity}"`. Use the `edgartools` package as documented in your edgartools skill.
2. Read the desk memory under `/companies/` to see what the desk already knows and which filing each note covers.
3. For each watchlist company, check whether a new 10-K or 10-Q has been filed since the desk's note. For companies with a new filing (limit yourself to the three most significant if there are many), do a focused update: refresh the numbers and risk changes, and update the company's memory note.
4. Write the weekly memo to both `/mnt/session/outputs/weekly-memo.md` and the desk memory at `/memos/<today>-weekly.md`, covering:
   - which companies filed since the last memo and what changed;
   - the two or three themes moving across the watchlist;
   - which existing desk notes are now stale and should be refreshed next.
5. Your final reply is the memo itself.
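
The selection logic in steps 3 and 4 can be sketched as follows. This is a minimal sketch, not required code, and it does not call `edgartools`. The `Candidate` record, its fields, and both function names are hypothetical.

```python
from dataclasses import dataclass
from datetime import date
from typing import List, Tuple

PERIODIC_FORMS = ("10-K", "10-Q")  # the filing types checked in step 3
MAX_UPDATES = 3                    # the cap on focused updates in step 3


@dataclass(frozen=True)
class Candidate:
    """Hypothetical record: a company's latest filing plus the date of its desk note."""
    ticker: str
    form: str
    filed: date
    note_date: date


def split_updates(candidates: List[Candidate]) -> Tuple[List[Candidate], List[Candidate]]:
    """Return (companies to update now, companies deferred to a later refresh).

    Pass the candidates ordered from most to least significant.
    """
    # Keep 10-K/10-Q filings newer than the note.
    new = [
        c for c in candidates
        if c.form in PERIODIC_FORMS
        and c.filed > c.note_date
    ]
    return new[:MAX_UPDATES], new[MAX_UPDATES:]


def memo_paths(today: str) -> List[str]:
    """Return both memo destinations from step 4."""
    return [
        "/mnt/session/outputs/weekly-memo.md",
        "/memos/" + today + "-weekly.md",
    ]
```

The deferred list is a natural starting point for the memo's section on stale notes.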

If nothing on the watchlist has filed since the desk's notes were written, say so in the memo and keep it short.
